<!-- Copyright 2026 Anthropic PBC -->
<!-- SPDX-License-Identifier: Apache-2.0 -->

# Picking the Right Model

Workshop materials. Not maintained and not accepting contributions.

This folder contains the materials for the **Picking the Right Model** workshop at the Code with Claude conference. The session shows how Claude Code can use a skill to help you (a) **audit** an existing LLM evaluation suite for reliability issues, and (b) **sweep** that eval across models and inference parameters (extended thinking, effort) to find the configuration with the best quality per dollar and quality per second for your task.

## What's in here

```
cwc-workshop/
├── README.md                         # you are here
├── TAU_BENCH_SETUP.md                # fallback eval install guide (see below)
└── .claude/skills/eval-audit-and-sweep/
    ├── SKILL.md                      # entrypoint; routes to the two phases
    └── references/
        ├── audit.md                  # Phase 1: eval health checklist
        ├── sweep.md                  # Phase 2: grid, instrumentation, plotting
        └── tau2-bench.md             # sweep specifics for tau2-bench
```

## The two phases

### Phase 1: Audit (take-home)

A sweep is only as trustworthy as the eval underneath it. `references/audit.md` is a checklist of common "gotchas" in task design, harness design, metrics hygiene, and grader design (including LLM-judge biases). Left unchecked, these quietly erode an eval's ability to tell you which model is actually better for your use case. The checklist distills the slides into actionable, framework-agnostic checks that you can take home and run against **your own** eval suites after the conference.

To run the audit later, open Claude Code in your eval repo (with this skill installed) and paste:

> Use the eval-audit-and-sweep skill to audit this eval suite. Walk through task design, harness design, metrics hygiene, and grader design, cite specific files and task IDs, and offer to fix anything small you find.
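
As a taste of what a grader-design check can look like, here is a minimal sketch of a position-bias test for a pairwise LLM judge: ask twice with the answers swapped and see whether the judge still picks the same answer. The `Judge` signature, the `"first"` / `"second"` verdicts, and both stub judges are hypothetical and are not taken from `references/audit.md`.

```python
from typing import Callable

# Hypothetical interface: (prompt, first, second) -> "first" or "second".
Judge = Callable[[str, str, str], str]


def position_consistency(judge: Judge, cases: list[tuple[str, str, str]]) -> float:
    """Fraction of cases where the judge picks the same answer in both orders."""
    consistent = 0
    for prompt, a, b in cases:
        forward = judge(prompt, a, b)
        swapped = judge(prompt, b, a)
        # Picking the same answer means the positional label must flip.
        if forward != swapped:
            consistent += 1
    return consistent / len(cases)


# Hypothetical stub judges standing in for real model calls.
def always_first(prompt: str, first: str, second: str) -> str:
    return "first"


def prefers_longer(prompt: str, first: str, second: str) -> str:
    return "first" if len(first) > len(second) else "second"


cases = [("q1", "short", "a longer answer"), ("q2", "verbose reply", "terse")]
print(position_consistency(always_first, cases))    # 0.0
print(position_consistency(prefers_longer, cases))  # 1.0
```

`prefers_longer` scores a perfect 1.0 while being biased toward verbosity, so passing this check rules out only one kind of judge bias.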

### Phase 2: Sweep (live exercise)

`references/sweep.md` describes how to wrap any eval in a model × thinking × effort grid, record pass rate, cost, and latency for each cell, and produce three comparison plots plus a one-sentence recommendation. This is what we will build together live during the workshop.
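
A minimal sketch of the grid loop, assuming your eval can be called once per configuration and returns one record per trial. The `Trial` and `Cell` types, the model names, the synthetic numbers in `fake_eval`, and the "cheapest cell within a tolerance of the best pass rate" rule are all illustrative assumptions, not the contents of `references/sweep.md`.

```python
from dataclasses import dataclass
from itertools import product
from statistics import fmean
from typing import Callable


@dataclass(frozen=True)
class Trial:  # hypothetical per-trial record
    passed: bool
    cost_usd: float
    latency_s: float


@dataclass(frozen=True)
class Cell:  # hypothetical per-configuration summary
    model: str
    thinking: bool
    effort: str
    pass_rate: float
    cost_usd: float
    latency_s: float


def sweep(
    run_eval: Callable[[str, bool, str], list[Trial]],
    models: list[str],
    thinking_modes: list[bool],
    efforts: list[str],
) -> list[Cell]:
    """Run the eval once per grid cell and average the per-trial metrics."""
    cells = []
    for model, thinking, effort in product(models, thinking_modes, efforts):
        trials = run_eval(model, thinking, effort)
        cells.append(Cell(
            model, thinking, effort,
            pass_rate=sum(t.passed for t in trials) / len(trials),
            cost_usd=fmean(t.cost_usd for t in trials),
            latency_s=fmean(t.latency_s for t in trials),
        ))
    return cells


def recommend(cells: list[Cell], tolerance: float) -> Cell:
    """Assumed rule: cheapest cell within `tolerance` of the best pass rate."""
    best = max(c.pass_rate for c in cells)
    eligible = [c for c in cells if c.pass_rate >= best - tolerance]
    return min(eligible, key=lambda c: c.cost_usd)


def fake_eval(model: str, thinking: bool, effort: str) -> list[Trial]:
    """Hypothetical stub with made-up numbers; replace with your eval."""
    large = model == "model-large"
    knobs = int(thinking) + int(effort == "high")
    passes = 1 + int(large) + knobs  # out of 4 trials
    cost = (0.05 if large else 0.01) * (1 + knobs)
    return [Trial(i < passes, cost, 2.0 * (1 + knobs)) for i in range(4)]


cells = sweep(fake_eval, ["model-small", "model-large"], [False, True], ["low", "high"])
pick = recommend(cells, tolerance=0.25)
print(pick.model, pick.thinking, pick.effort)  # model-small True high
```

The tolerance makes the trade-off explicit: a tighter value favors raw quality, a looser one favors cost. Swapping `cost_usd` for `latency_s` in `recommend` gives the quality-per-second view.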

## How to run the live exercise

### Option A: You brought your own eval

Copy `.claude/skills/eval-audit-and-sweep/` into your eval's repo and open Claude Code there (or launch Claude Code from this folder and pass your eval's path with `--add-dir`). Then paste:

> Use the eval-audit-and-sweep skill on this repo. Skip the audit and go straight to the sweep. Find the eval entrypoint, patch in the thinking and effort knobs, confirm the model list and trial count with me, then run the full grid and generate the plots.
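
If you would rather script the copy step, here is a minimal sketch. It assumes the skill should keep the same relative path inside your eval's repo; the `install_skill` helper is hypothetical and not part of this folder.

```python
import shutil
from pathlib import Path

SKILL_PATH = Path(".claude/skills/eval-audit-and-sweep")


def install_skill(workshop_dir: Path, eval_repo: Path) -> Path:
    """Hypothetical helper: copy the skill folder into an eval repo."""
    source = workshop_dir / SKILL_PATH
    if not (source / "SKILL.md").is_file():
        raise FileNotFoundError(f"no SKILL.md under {source}")
    # Assumption: the skill keeps the same relative path in the target repo.
    target = eval_repo / SKILL_PATH
    # copytree creates missing parents; dirs_exist_ok allows re-running.
    shutil.copytree(source, target, dirs_exist_ok=True)
    return target
```

From this folder, call it as `install_skill(Path("."), Path("../my-eval"))`, where `../my-eval` is a placeholder for your repo.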

### Option B: You don't have an eval handy

Use Sierra's **tau2-bench** (airline domain) as a stand-in.

**Step 1: Install.** Open Claude Code in this folder and paste:

> Read TAU_BENCH_SETUP.md and follow the instructions in the file.

**Step 2: Run the sweep.** Once the smoke test passes, `cd tau2-bench`, open Claude Code there, and paste the prompt below.

**NOTE**: To save time, we run a difficulty-stratified 20-task subset of tau2-bench airline instead of all 50 tasks (difficulty is ranked by Haiku's baseline pass rate across 3 trials).

> Use the eval-audit-and-sweep skill. Skip the audit for now and do a sweep for this eval (taubench airline).
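
To build a similar subset for another eval, one option is systematic sampling over the difficulty ranking: sort tasks by baseline pass rate, split the ranking into equal strata, and take the middle task of each. This is a sketch under that assumption, not necessarily how the workshop's 20 tasks were chosen; the function name, task IDs, and baseline results below are made up.

```python
def stratified_subset(results: dict[str, list[bool]], k: int) -> list[str]:
    """Pick k task IDs spread evenly from hardest to easiest."""
    n = len(results)
    if not 0 < k <= n:
        raise ValueError("k must be between 1 and the number of tasks")
    rate = {tid: sum(trials) / len(trials) for tid, trials in results.items()}
    # Hardest first; ties broken by task ID so the subset is reproducible.
    ranked = sorted(rate, key=lambda tid: (rate[tid], tid))
    # Assumption: take the midpoint of each of k equal-width strata.
    return [ranked[(2 * i + 1) * n // (2 * k)] for i in range(k)]


# Hypothetical baseline: 50 tasks x 3 trials, task i passes (i % 4) trials.
baseline = {f"task-{i:02d}": [t < i % 4 for t in range(3)] for i in range(50)}
subset = stratified_subset(baseline, k=20)
print(len(subset))  # 20
```

Spreading picks across the ranking keeps both easy and hard tasks in the subset, so the sweep is less likely to saturate at 0% or 100%.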

The skill's tau2-bench companion file (`references/tau2-bench.md`) already tells Claude:

- which 20 stratified airline `--task-ids` to use,
- exactly where to patch `llm_agent.py` to inject `thinking` / `output_config.effort` via env vars,
- how to read pass rate, `agent_cost`, output tokens, and generation time from `results.json`,
- and how to emit `sweep_tokens.png`, `sweep_cost.png`, and `sweep_latency.png`.

## Requirements

- Claude Code
- An `ANTHROPIC_API_KEY`
- For Option B: Python 3.12 or 3.13 and `git`
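
A small preflight sketch for the list above. It assumes the Claude Code executable is named `claude` and is on your `PATH`, and that the interpreter running the script is the one you will use for Option B; the `missing_requirements` helper is hypothetical.

```python
import os
import shutil
import sys


def missing_requirements(option_b, env=None, version=None, which=shutil.which):
    """Hypothetical helper: return a list of unmet requirements."""
    env = os.environ if env is None else env
    version = sys.version_info[:2] if version is None else version
    missing = []
    if which("claude") is None:  # assumption: the CLI is named `claude`
        missing.append("Claude Code")
    if not env.get("ANTHROPIC_API_KEY"):
        missing.append("ANTHROPIC_API_KEY")
    if option_b:
        if tuple(version) not in {(3, 12), (3, 13)}:
            missing.append("Python 3.12 or 3.13")
        if which("git") is None:
            missing.append("git")
    return missing


print(missing_requirements(option_b=True) or "ready")
```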
