<!-- Copyright 2026 Anthropic PBC -->
<!-- SPDX-License-Identifier: Apache-2.0 -->

# τ-bench setup (for attendees without an eval)

τ-bench is Sierra's open-source benchmark for agentic tool use. The maintained repo is `sierra-research/tau2-bench` (Sierra marks the original `tau-bench` repo as outdated); cloning it gets you the current τ³ task set with the corrected airline/retail domains. The CLI is still `tau2`. An agent talks to a simulated user over multiple turns, calls domain tools (look up reservations, change flights, issue refunds), and is scored pass/fail on whether the final database state matches the goal. A 20-task slice of the `airline` domain runs in roughly 5-10 minutes per model, which makes it a good stand-in eval for the sweep exercise.
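
To make "scored on final database state" concrete, here is a minimal sketch of the idea. The `score` function and the reservation records are hypothetical, this is not tau2's evaluator, and the real one may check more than the database.

```python
def score(final_db, goal_db):
    """Hypothetical scorer: all-or-nothing comparison of end states."""
    # Dict equality ignores key order, so only the contents matter.
    return 1.0 if final_db == goal_db else 0.0


# Made-up records, not tau2's schema.
goal = {"R1": {"status": "cancelled", "refund": 120}}
correct = {"R1": {"refund": 120, "status": "cancelled"}}
forgot_refund = {"R1": {"status": "cancelled", "refund": 0}}

print(score(correct, goal))        # 1.0
print(score(forgot_refund, goal))  # 0.0
```

Under this scheme the route the agent takes doesn't matter and there is no partial credit, so a single task scores either 0.0 or 1.0.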

If you already have your own eval, skip this file entirely and point the `eval-audit-and-sweep` skill at your code instead.

> **If you're letting Claude Code run this setup for you:** Claude, before executing anything below, use the `AskUserQuestion` tool to confirm the user's preferences in one shot:
> 1. Installer (`pip` in a fresh venv, or `uv`), so you run the matching commands and prefix `tau2` with `uv run` if needed.
> 2. Where to clone the repo (default: a `tau2-bench/` subfolder of the current directory).
>
> Detect the operating system from the environment rather than asking; you already have it.
>
> Then adapt the commands below to those answers rather than running them verbatim.
>
> Checkpoints to surface as you go:
> - **Python version.** Run `python3 --version` first. `pyproject.toml` permits 3.12 and 3.13, but 3.13 removed `audioop` from the stdlib and tau2's base install imports it unconditionally. Prefer 3.12 when available; if you end up on 3.13 you MUST also `pip install audioop-lts` after `pip install -e .` (see "Python 3.13: install `audioop-lts`" below). If `python3` is neither 3.12 nor 3.13, don't reach for a new install yet: list every interpreter the user already has (`which -a python3`, `uv python list`, `pyenv versions`) and pick whichever satisfies the constraint with the fewest workarounds. The existing environment is data, not an obstacle. If nothing qualifies and you do download a new interpreter, verify it actually runs (`python3.12 --version`) before building on it. Downloaded binaries can be blocked by OS security policy, corporate endpoint tooling, or quarantine flags, and the failure (SIGKILL, exit 137) won't explain why.
> - **API key handling.** Don't ask the user to paste their key into chat, and don't `echo`/`printf` it to a file: that leaks it into your transcript. Don't ask whether `ANTHROPIC_API_KEY` is exported either; check programmatically: `python3 -c "import os; print('set' if os.environ.get('ANTHROPIC_API_KEY') else 'missing')"`. In both cases, copy `.env.example` to `.env` first. If `set`, write the key into `.env` with a small Python snippet that reads the env var and does a string replace on the placeholder (never print the value). If `missing`, tell the user to edit that line themselves; do not offer to read the key from any other location.
> - **Don't tail `results.json` for progress.** tau2 creates the results file up-front with `"simulations": []` and only writes entries once the whole run finishes. If you background the run, wait for the process to exit (e.g. `until ! pgrep -f "tau2 run" > /dev/null; do sleep 3; done`) before inspecting results. Stdout is also heavily buffered, so a `tail -f` of the captured output will look silent for minutes. This applies in the foreground too: even a 1-task smoke test prints nothing for 1-2 minutes before the metrics panel appears. Don't assume the process is hung.
> - **Shell state doesn't persist between Bash calls in most harnesses.** `cd` into the repo sticks (working directory is preserved), but `source .venv/bin/activate` does NOT carry across separate tool invocations. Either chain every command with `&&` after `source .venv/bin/activate`, or call the venv binaries by absolute path (`.venv/bin/pip`, `.venv/bin/tau2`). Running `pip install` or `tau2` without re-activating will hit the system Python and fail confusingly.
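
The "Python version" checkpoint above can be sketched as a short script: run each candidate interpreter to prove it works, then prefer 3.12 over 3.13. The `probe` and `choose` helpers and the candidate names are assumptions for illustration. It only searches `PATH`, so you would add any paths reported by `uv python list` or `pyenv versions` yourself.

```python
import shutil
import subprocess

PREFERRED = [(3, 12), (3, 13)]  # 3.12 first: it needs no audioop backport


def probe(exe):
    """Hypothetical helper: return (major, minor), or None if exe won't run."""
    code = "import sys; print(sys.version_info[0], sys.version_info[1])"
    try:
        out = subprocess.run(
            [exe, "-c", code], capture_output=True, text=True, timeout=15
        )
    except (OSError, subprocess.TimeoutExpired):
        return None
    if out.returncode != 0:  # also covers a binary killed by a signal
        return None
    major, minor = out.stdout.split()
    return int(major), int(minor)


def choose(versions):
    """Hypothetical helper: best interpreter from {path: version}, or None."""
    for wanted in PREFERRED:
        for exe, version in versions.items():
            if version == wanted:
                return exe
    return None


# Assumed candidate names; extend this with uv or pyenv paths.
paths = [shutil.which(n) for n in ("python3.12", "python3.13", "python3")]
found = {p: probe(p) for p in paths if p}
print(choose(found) or "no suitable interpreter on PATH")
```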

## Prerequisites

- Python 3.12 or 3.13 (hard requirement from `pyproject.toml`; check with `python3 --version`)
- An `ANTHROPIC_API_KEY`
- `git`
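
A minimal sketch that checks all three prerequisites at once without printing the key. The `check_prereqs` helper is hypothetical and assumes you run it with the interpreter you plan to build the venv from.

```python
import os
import shutil
import sys


def check_prereqs(version, env, git_path):
    """Hypothetical helper: map each prerequisite to True or False."""
    return {
        # Mirrors requires-python = ">=3.12,<3.14".
        "python": (3, 12) <= tuple(version[:2]) < (3, 14),
        # Only presence is reported; the value never leaves this function.
        "api_key": bool(env.get("ANTHROPIC_API_KEY")),
        "git": git_path is not None,
    }


status = check_prereqs(sys.version_info, os.environ, shutil.which("git"))
for name, ok in status.items():
    print(f"{name}: {'ok' if ok else 'missing'}")
```

An `api_key: missing` line only means the variable isn't exported; you can still put the key in `.env` by hand.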

## Install

Use a fresh virtualenv so tau2's pinned dependencies don't fight with whatever else is in your global Python:

```bash
git clone https://github.com/sierra-research/tau2-bench
cd tau2-bench
python3 -m venv .venv
source .venv/bin/activate
pip install -e .
```

If pip prints a red `ERROR: pip's dependency resolver...` block about unrelated packages, ignore it; the install succeeded as long as the last line starts with `Successfully installed` and lists `tau2-1.0.0`.
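
If the pip output has scrolled away, you can ask the environment directly. This is a small sketch assuming the distribution is named `tau2`, as pip's success line suggests; `installed_version` is a hypothetical helper.

```python
from importlib.metadata import PackageNotFoundError, version


def installed_version(dist):
    """Hypothetical helper: installed version string, or None if absent."""
    try:
        return version(dist)
    except PackageNotFoundError:
        return None


# Assumes the distribution name is "tau2".
print(installed_version("tau2") or "tau2 is not installed in this environment")
```

Run it with `.venv/bin/python` so it inspects the venv rather than the system Python.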

### If you picked `uv` instead of `pip`

Run `uv sync` in place of the venv + `pip install -e .` above. Then stay in `uv` for everything downstream.

Tools that manage their own environment (`uv`, `poetry`, `hatch`, `conda`) are not interchangeable with tools that mutate whatever's active (`pip`, `conda install`). Mixing them silently installs into the wrong place, and the failure surfaces later as an import error, not at install time.

Concretely, with `uv`:
- `uv add <package>` for dependencies (persists in the lockfile, survives `uv sync`), not bare `pip install`.
- `uv run tau2 ...` or `uv run python ...` for execution, not bare `python` or `tau2`.
- Verify the dep is reachable from the same entrypoint you'll actually use: `uv run python -c "import X"`, not whichever `python3` your shell resolves.

The general principle: install and execute through the same path, and verify through that path too. A package that imports fine in one environment proves nothing about another.
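
One way to check this is to print which interpreter is running and where a module resolves from. A minimal sketch; the `locate` helper and the filename `where.py` are hypothetical.

```python
import importlib.util
import sys


def locate(module):
    """Hypothetical helper: where a top-level module would load from."""
    spec = importlib.util.find_spec(module)  # looks it up without importing
    if spec is None:
        return None
    return spec.origin or "(namespace package)"


print("interpreter:", sys.executable)
# The two prefixes differ inside a virtual environment.
print("in a venv:", sys.prefix != sys.base_prefix)
print("tau2:", locate("tau2") or "not importable here")
```

Save it as `where.py`, then compare `uv run python where.py` with `python3 where.py`. If the two disagree, trust the one that matches how you will launch `tau2`.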

### Python 3.13: install `audioop-lts`

If your active interpreter is 3.13, run:

```bash
pip install audioop-lts
```

Python 3.13 removed `audioop` from the stdlib. `tau2.voice.utils.audio_preprocessing` imports it unconditionally, and that module is pulled in by the base import chain (`tau2.cli` → `runner` → `evaluator` → `agent.base.streaming` → `voice.utils.audio_preprocessing`), so every `tau2 run` will crash with `ModuleNotFoundError: No module named 'audioop'` until the backport is installed. On 3.12 this is not needed.
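
To find out whether this applies before `tau2 run` crashes, a quick check along these lines should do. The `needs_backport` helper is hypothetical; run it with the same interpreter that runs `tau2`.

```python
import importlib.util
import sys


def needs_backport(version, audioop_found):
    """Hypothetical helper: True on 3.13+ when audioop can't be found."""
    return tuple(version[:2]) >= (3, 13) and not audioop_found


# find_spec locates the module without importing it.
found = importlib.util.find_spec("audioop") is not None
if needs_backport(sys.version_info, found):
    print("install audioop-lts before running tau2")
else:
    print("no backport needed")
```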

### Known gotchas (especially on `uv`)

`uv` builds a **universal lock** across the full `requires-python` range and all optional extras, so a single broken dep anywhere in `pyproject.toml` breaks `uv sync` even if you'd never install that extra. Plain `pip install -e .` is much more forgiving and is the recommended fallback if any of this turns hairy.

The three failure modes I've hit, in order of how likely you are to see them:

1. **`requires-python = ">=3.12,<3.14"` + Python 3.13 active.** Some transitive deps (e.g. `aws-sdk-bedrock-runtime`) have no 3.13 wheel, so uv's 3.13 resolution split fails even when your active interpreter is 3.12. Fix: narrow the line to `">=3.12,<3.13"` in the local clone's `pyproject.toml`. Do NOT just pass `--python 3.12` — the universal lock still resolves for 3.13.

2. **Private PyPI mirror gates unapproved packages.** If your environment proxies PyPI (common in corporate setups) and you see `Because there are no versions of <package>` for something that clearly exists on public PyPI, the mirror is blocking it. Fastest path: if the package belongs to an unused extra (`voice` is the usual culprit, e.g. `aws-sdk-bedrock-runtime`, `livekit-agents`), delete that whole extra block from `pyproject.toml` and remove it from the `all = [...]` meta-extra. The airline smoke test needs only the base install, not `voice`, `knowledge`, `gym`, or `experiments`.

3. **`livekit-agents>=1.5.0` has no win32 resolution.** Same mitigation: drop the `voice` extra.

If you end up editing `pyproject.toml`, also delete the stale `uv.lock` before re-running `uv sync`. Don't commit these edits; they're local workarounds, not upstream fixes.
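
The workarounds above can be sketched as plain text edits. The helper names are hypothetical, and `drop_extra` assumes the extra is written as a multi-line array (`voice = [` on one line, the closing `]` alone at the start of a later line), so check the file's layout first.

```python
import re
from pathlib import Path


def narrow_python(text):
    """Hypothetical helper: take 3.13 out of uv's universal lock."""
    return text.replace('">=3.12,<3.14"', '">=3.12,<3.13"')


def drop_extra(text, name):
    """Hypothetical helper: delete one optional-dependency block."""
    # Assumed layout: `name = [` ... `]` with the `]` at the start of a line.
    pattern = rf"^{re.escape(name)} = \[\n.*?^\]\n"
    return re.sub(pattern, "", text, count=1, flags=re.MULTILINE | re.DOTALL)


def apply_workarounds(repo):
    """Rewrite pyproject.toml in place and remove the stale lockfile."""
    pyproject = Path(repo) / "pyproject.toml"
    text = drop_extra(narrow_python(pyproject.read_text()), "voice")
    pyproject.write_text(text)
    (Path(repo) / "uv.lock").unlink(missing_ok=True)
```

Call `apply_workarounds(".")` from the repo root and review the result with `git diff`. The sketch leaves the `all = [...]` meta-extra alone, so remove `voice` from it by hand.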

### Configure your API key

```bash
cp .env.example .env
```

Open `.env` and replace `<your_key_here>` on the `ANTHROPIC_API_KEY=` line with your real key. You can leave the OpenAI / ElevenLabs / Deepgram / OpenRouter lines as-is; they aren't used in this workshop.

> **Claude:** check whether the key is reachable before doing anything else:
>
> ```bash
> python3 -c "import os; print('set' if os.environ.get('ANTHROPIC_API_KEY') else 'missing')"
> ```
>
> If `set`, write it in with a small Python snippet so the key never hits your transcript:
>
> ```bash
> python3 -c "
> import os
> key = os.environ['ANTHROPIC_API_KEY']
> with open('.env') as f: s = f.read()
> s = s.replace('ANTHROPIC_API_KEY=<your_key_here>', f'ANTHROPIC_API_KEY={key}')
> with open('.env','w') as f: f.write(s)
> "
> ```
>
> If `missing`, tell the user to open `.env` and replace `<your_key_here>` themselves, then continue. Don't go hunting for the key in shell profiles or credential stores.
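
`str.replace` does nothing, silently, if the placeholder text doesn't match, so it's worth confirming the edit landed. A minimal sketch that reports status without revealing the key; `key_status` is a hypothetical helper and assumes plain `NAME=value` lines in `.env`.

```python
from pathlib import Path


def key_status(env_text):
    """Hypothetical helper: describe the key line without returning its value."""
    for line in env_text.splitlines():
        # Assumes unquoted NAME=value lines with no `export` prefix.
        name, sep, value = line.strip().partition("=")
        if sep and name == "ANTHROPIC_API_KEY":
            unset = value.strip() in ("", "<your_key_here>")
            return "placeholder" if unset else "configured"
    return "absent"


env_file = Path(".env")
print(key_status(env_file.read_text()) if env_file.exists() else "no .env file")
```

`configured` only means the placeholder is gone; the smoke test is what proves the key works.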

tau2 routes model calls through LiteLLM, so Claude models are addressed as `anthropic/claude-<id>` (e.g. `anthropic/claude-haiku-4-5`).

## Smoke test (1 task, cheap)

Verify the wiring before the workshop:

```bash
tau2 run \
  --domain airline \
  --agent-llm anthropic/claude-haiku-4-5 \
  --user-llm anthropic/claude-haiku-4-5 \
  --num-tasks 1 \
  --num-trials 1
```

This takes 1-2 minutes and may sit quietly while the agent and simulated user exchange turns. **Success = the process exits cleanly and prints the `Agent Performance Metrics` panel.** `Average Reward` will be 0.0 or 1.0 depending on the task draw; either is fine, because the smoke test only checks that the wiring works. Treat it as a failure only if the process errors out or no metrics panel appears. Raw results are written to `data/simulations/<timestamp>_.../results.json`; run `tau2 view` to browse them interactively.

One-shot command to parse the newest results file without improvising paths:

```bash
python3 -c "import json,glob; p=sorted(glob.glob('data/simulations/*/results.json'))[-1]; d=json.load(open(p)); s=d['simulations'][0]; print('file:', p); print('reward:', s['reward_info']['reward']); print('termination:', s.get('termination_reason'))"
```
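
The one-liner reads only the first simulation and raises `IndexError` while the list is still empty. For multi-task runs, a sketch like this averages over all of them. The helper names are hypothetical, and it assumes every entry has the same `reward_info.reward` field with a 0.0 or 1.0 value.

```python
import glob
import json


def newest_results(root="data/simulations"):
    """Hypothetical helper: latest results.json, or None if there is none."""
    # Directory names start with a timestamp, so name order is time order.
    paths = sorted(glob.glob(f"{root}/*/results.json"))
    return paths[-1] if paths else None


def pass_rate(results):
    """Hypothetical helper: mean reward, or None if the run hasn't finished."""
    sims = results["simulations"]
    if not sims:  # the list stays empty until the whole run completes
        return None
    # Assumes 0.0/1.0 rewards, so the mean equals the pass rate.
    return sum(s["reward_info"]["reward"] for s in sims) / len(sims)


path = newest_results()
if path is None:
    print("no results yet")
else:
    with open(path) as f:
        print(path, "pass rate:", pass_rate(json.load(f)))
```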

> **Claude, if you're running this in the background:** `tau2` buffers stdout, and `results.json` is created up-front with `"simulations": []` and only populated once the run finishes. Don't try to infer progress by tailing either one. Wait for the process to exit (e.g. `until ! pgrep -f "tau2 run" > /dev/null; do sleep 3; done` in a background task), then read the output file and `results.json`.
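
If you control how the run is launched, an alternative to polling with `pgrep` is to own the child process and block on it, which also gives you the exit code. A minimal sketch; `run_and_wait` and the log filename are hypothetical, and the `.venv/bin/tau2` path assumes the pip install run from the repo root.

```python
import subprocess

# Same flags as the smoke test; the binary path assumes the pip + venv install.
SMOKE_TEST = [
    ".venv/bin/tau2", "run",
    "--domain", "airline",
    "--agent-llm", "anthropic/claude-haiku-4-5",
    "--user-llm", "anthropic/claude-haiku-4-5",
    "--num-tasks", "1",
    "--num-trials", "1",
]


def run_and_wait(cmd, log_path):
    """Hypothetical helper: block until cmd exits, then return its exit code."""
    with open(log_path, "w") as log:
        # stderr is merged into the same file so tracebacks are captured too.
        done = subprocess.run(cmd, stdout=log, stderr=subprocess.STDOUT)
    return done.returncode
```

`run_and_wait(SMOKE_TEST, "smoke.log")` returns only after `tau2` has exited, so the log and `results.json` are safe to read at that point.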

## Next step

Once the smoke test passes, open Claude Code in the `tau2-bench` directory and ask it to run the `eval-audit-and-sweep` skill. Phase 2 of that skill reads a tau2-bench-specific companion file, so it already knows where to patch the harness for thinking/effort, which 20 stratified airline tasks to use, and how to read results. It will build the full model × thinking × effort grid, run it across multiple trials, and produce the three comparison plots (pass rate vs output tokens, cost, and latency).
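
The grid multiplies quickly, so a rough budget helps before you start. In this sketch the model names are made-up placeholders (the skill picks the real ones); the thinking and effort levels follow the skill's grid.

```python
from itertools import product

# Placeholder models; the skill defines the real values.
models = ["model-a", "model-b"]
thinking = [False, True]
effort = ["low", "medium", "high"]
num_tasks, num_trials = 20, 3  # sample trial count; the skill runs multiple trials

grid = list(product(models, thinking, effort))  # one tuple per cell
simulations = len(grid) * num_tasks * num_trials

print(len(grid), "cells")          # 12 cells
print(simulations, "simulations")  # 720 simulations
```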


## Workshop run

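This is the command the sweep will wrap. Swap `--agent-llm` for each cell in your grid, and keep `--user-llm` fixed on Haiku so the simulated user stays constant. Replace `<MODEL_UNDER_TEST>` (angle brackets included) before running; the shell would otherwise treat them as redirections.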

```bash
tau2 run \
  --domain airline \
  --agent-llm anthropic/<MODEL_UNDER_TEST> \
  --user-llm anthropic/claude-haiku-4-5 \
  --num-tasks 20 \
  --num-trials 1
```
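
A minimal sketch of such a wrapper, covering the model axis only (thinking and effort need the harness patch the skill applies). `build_command`, `sweep`, and the model IDs are hypothetical; the flags are the ones in the command above, and `tau2` is assumed to be on `PATH`.

```python
import shlex
import subprocess

USER_LLM = "anthropic/claude-haiku-4-5"  # held constant across cells


def build_command(model, num_tasks=20, num_trials=1):
    """Hypothetical helper: argv for one cell of the sweep."""
    return [
        "tau2", "run",  # assumes an activated venv
        "--domain", "airline",
        "--agent-llm", f"anthropic/{model}",
        "--user-llm", USER_LLM,
        "--num-tasks", str(num_tasks),
        "--num-trials", str(num_trials),
    ]


def sweep(models, dry_run=True):
    """Hypothetical helper: print each command, and run it unless dry_run."""
    for model in models:
        cmd = build_command(model)
        print(shlex.join(cmd))
        if not dry_run:
            subprocess.run(cmd, check=True)  # stop at the first failed cell


# Placeholder IDs; substitute the models you are comparing.
sweep(["model-a", "model-b"])
```

The dry run is the default so you can read the commands before spending tokens; pass `dry_run=False` to execute them. With `uv`, prepend `"uv", "run"` to the argument list.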

